# Welcome to Anthropic's Prompt Engineering Interactive Tutorial

## Course introduction and goals

This course gives you a comprehensive, step-by-step understanding of how to engineer optimal prompts for Claude.

**After completing this course, you will be able to**:
- Master the basic structure of a good prompt
- Recognize common failure modes and apply the '80/20' techniques (the few fixes that resolve most problems) to address them
- Understand Claude's strengths and weaknesses
- Build strong prompts from scratch for common use cases

## Course structure and content

This course gives you many chances to practice writing and troubleshooting prompts yourself. It is divided into **9 chapters with accompanying exercises**, plus an appendix of more advanced methods. You should **work through the course in chapter order**.

**Each lesson has an "Example Playground" area** at the bottom, where you can experiment with the lesson's examples and see for yourself how changing a prompt changes Claude's response. There is also an [answer key](https://docs.google.com/spreadsheets/d/1jIxjzUWG-6xBVIa2ay6yDpLyeuOh_hR_ZB75a47KX_E/edit?usp=sharing).

Note: This tutorial uses Claude 3 Haiku, the smallest, fastest, and cheapest model in the Claude 3 family. The family includes [two other models](https://docs.anthropic.com/claude/docs/models-overview), Claude 3 Sonnet and Claude 3 Opus. Both are more intelligent than Haiku, and Opus is the most intelligent of the three.
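
As a rough idea of what a playground experiment looks like, here is a minimal sketch that builds Messages API requests for Claude 3 Haiku and varies only the prompt. The `build_request` helper and the sample prompts are hypothetical.

```python
# Model ID for Claude 3 Haiku.
MODEL_NAME = "claude-3-haiku-20240307"


def build_request(prompt: str, system_prompt: str = "", max_tokens: int = 300) -> dict:
    """Hypothetical helper: assemble the parameters for one Messages API call."""
    request = {
        "model": MODEL_NAME,
        "max_tokens": max_tokens,
        "messages": [{"role": "user", "content": prompt}],
    }
    # Send the system prompt in the top-level `system` field.
    if system_prompt:
        request["system"] = system_prompt
    return request


# Three variants to compare: vague, direct, and direct with an assigned role.
vague = build_request("Write about robots.")
direct = build_request("Write a haiku about robots. Skip the preamble.")
with_role = build_request(
    "Write a haiku about robots. Skip the preamble.",
    system_prompt="You are a poet who favors concrete imagery.",
)
```

With the `anthropic` Python SDK, a dictionary like this can be sent with `client.messages.create(**direct)`. Changing one element at a time makes it easier to see which edit caused a change in the response.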

*This tutorial is also available on [Google Sheets using Anthropic's Claude for Sheets extension](https://docs.google.com/spreadsheets/d/19jzLgRruG9kjUQNKtCg1ZjdD6l6weA6qRXG5zLIAhC8/edit?usp=sharing). We recommend that version because it is more user-friendly.*

When you are ready to begin, go to `01_Basic Prompt Structure`.

## Table of Contents

Each chapter consists of a lesson and a set of exercises.

### Beginner
- **Chapter 1:** Basic Prompt Structure

- **Chapter 2:** Being Clear and Direct

- **Chapter 3:** Assigning Roles

### Intermediate
- **Chapter 4:** Separating Data from Instructions

- **Chapter 5:** Formatting Output & Speaking for Claude

- **Chapter 6:** Precognition (Thinking Step by Step)

- **Chapter 7:** Using Examples
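
The four intermediate techniques can be combined in a single message list. The sketch below is one possible arrangement, not the course's own code; the sentiment task, the tag names (`<review>`, `<reasoning>`, `<label>`), and the `build_messages` helper are all hypothetical.

```python
# Chapter 4: fixed instructions, with variable data wrapped in tags (hypothetical names).
# Chapter 6: the instructions ask for reasoning before the final answer.
TEMPLATE = (
    "Classify the sentiment of the review in <review> tags as positive or negative. "
    "Reason step by step in <reasoning> tags, then give the label in <label> tags.\n"
    "<review>{review}</review>"
)


def build_messages(review: str) -> list:
    """Hypothetical helper: return the message list for one classification."""
    return [
        # Chapter 7: one worked example, written as an earlier exchange.
        {
            "role": "user",
            "content": TEMPLATE.format(review="The battery died within an hour."),
        },
        {
            "role": "assistant",
            "content": "<reasoning>Short battery life is a complaint.</reasoning>\n"
                       "<label>negative</label>",
        },
        # The real input, substituted into the same template.
        {"role": "user", "content": TEMPLATE.format(review=review)},
        # Chapter 5: speak for Claude by prefilling the start of its reply.
        {"role": "assistant", "content": "<reasoning>"},
    ]


messages = build_messages("Setup took two minutes and it works perfectly.")
```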

### Advanced
- **Chapter 8:** Avoiding Hallucinations

- **Chapter 9:** Building Complex Prompts (Industry Use Cases)
  - Complex Prompts from Scratch - Chatbot
  - Complex Prompts for Legal Services
  - **Exercise:** Complex Prompts for Financial Services
  - **Exercise:** Complex Prompts for Coding
  - Congratulations & Next Steps

- **Appendix:** Beyond Standard Prompting
  - Chaining Prompts
  - Tool Use
  - Search & Retrieval
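
To illustrate the first appendix topic, prompt chaining, here is a minimal sketch in which the output of one prompt becomes the input of the next. The `summarize_then_review` function and its prompts are hypothetical, and `fake_model` is a stand-in for a real call to Claude so the example runs offline.

```python
from typing import Callable


def summarize_then_review(text: str, call_model: Callable[[str], str]) -> str:
    """Hypothetical two-step chain: draft a summary, then ask for a revision."""
    draft = call_model(
        f"Summarize the text in <text> tags in one sentence.\n<text>{text}</text>"
    )
    # The second prompt receives both the source text and the first step's output.
    return call_model(
        "Check the summary against the text and return a corrected version.\n"
        f"<text>{text}</text>\n<summary>{draft}</summary>"
    )


prompts_seen = []


def fake_model(prompt: str) -> str:
    """Stand-in for a real model call: record the prompt, return a numbered reply."""
    prompts_seen.append(prompt)
    return f"reply {len(prompts_seen)}"


result = summarize_then_review("The course has nine chapters.", fake_model)
print(result)  # prints "reply 2"
```

Passing the model call in as a parameter lets you inspect each intermediate prompt before swapping in a real API call.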